# Managed Agents MCP server has moved

This example now lives in the Claude Quickstarts repo:

**[claude-quickstarts/managed-agents/mcp-server-typescript](https://github.com/anthropics/claude-quickstarts/tree/main/managed-agents/mcp-server-typescript)**

It is a runnable app rather than a notebook, and runnable apps belong in [claude-quickstarts](https://github.com/anthropics/claude-quickstarts). This repo keeps the notebook demos.

## If you set up the old version

The nine tools and both transports (stdio and HTTP) work as they did before. Five things changed in the move:

- The directory is `mcp-server-typescript`, not `cma-mcp`. If you registered the stdio server with an absolute path, register it again from the new location.
- The bearer token variable is `MANAGED_AGENTS_MCP_TOKEN`, not `CMA_MCP_TOKEN`. The token must be at least 32 characters long, or the HTTP server refuses to start.
- The HTTP server binds to `127.0.0.1` by default; the old one listened on every interface. To serve it from another address, set `HOST` and list the public hostname in `ALLOWED_HOSTS`. Requests with any other `Host` header are refused.
- `ALLOWED_AGENT_IDS` is new. If it is unset, the token reaches every agent in the workspace, as before. Set it to a comma-separated list of agent IDs to limit the server to those agents.
- The environment is defined in `environment.yaml` and created with the [`ant` CLI](https://platform.claude.com/docs/en/cli-sdks-libraries/cli/quickstart). The inline `--config` command is gone.
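The variable changes above can be sketched as a short shell snippet, run before starting the HTTP server. It assumes the server reads these settings from the process environment. The variable names and the 32-character minimum come from the list; the bind address `0.0.0.0`, the hostname `mcp.example.com`, and the two agent IDs are hypothetical placeholders.

```shell
# Assumption: the server reads these settings from the process environment.

# Reuse the old token if it meets the 32-character minimum.
old_token="${CMA_MCP_TOKEN:-}"
if [ "${#old_token}" -ge 32 ]; then
  MANAGED_AGENTS_MCP_TOKEN="$old_token"
else
  # Otherwise generate one: 32 random bytes as hex is 64 characters.
  MANAGED_AGENTS_MCP_TOKEN="$(od -An -v -N32 -tx1 /dev/urandom | tr -d ' \n')"
fi
export MANAGED_AGENTS_MCP_TOKEN
unset CMA_MCP_TOKEN old_token

# Only needed when serving from an address other than 127.0.0.1.
# Both values are hypothetical placeholders.
export HOST="0.0.0.0"
export ALLOWED_HOSTS="mcp.example.com"

# Optional: limit the server to these agents (hypothetical placeholder IDs).
export ALLOWED_AGENT_IDS="agent_example1,agent_example2"
```

If the snippet generates a new token, HTTP clients need the new value too. For a local-only setup, skip the `HOST` and `ALLOWED_HOSTS` lines and keep the default binding.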

The last version of the code that lived here is at [`6b671ef`](https://github.com/anthropics/claude-cookbooks/tree/6b671ef60ada2a8d3b0c07cadb424172da5135f5/managed_agents/cma-mcp).
